# Changelog

## [0.1.2](https://github.com/anthropics/anthropic-cli/compare/sandboxes-v0.1.1...sandboxes-v0.1.2) (2026-12-09)

### Bug Fixes

* **sandboxes:** update the sandbox image's `ant` from 2.5.0 to 2.16.0


### Chores

* bump Go SDK to v2.20.0

## [0.1.1](https://github.com/anthropics/anthropic-cli/compare/sandboxes-v0.1.0...sandboxes-v0.1.1) (2026-11-24)

### Bug Fixes

* **sandboxes:** make the worker's start check reliable under packet loss

  The check now has to pass twice in a row and waits longer for each address, so a worker takes a few seconds longer to start.

* **sandboxes:** use the v1beta1 Agent Sandbox API on GKE clusters that serve it

  GKE 1.37.2-gke.1325000 removes the API version that 0.1.0 uses. Upgrade before the cluster reaches that GKE version, and follow "Upgrading a GKE cluster" in `sandboxes/kubernetes/README.md`, which also covers Google's warning about upgrades to 1.36.3-gke.1767000 or later. On `gke`, the 0.1.0 dispatcher image does not start under this chart, so update pinned digests or `image.tag` in the same upgrade.

  The chart has a new setting, `gke.sandboxAPIVersion`, and refuses an upgrade run with Helm 4.0.0 through 4.1.0 on a cluster that serves both API versions. The dispatcher has a new flag, `-claim-mode`, and `-api-version` accepts `auto`.
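
To see before upgrading whether a Helm client falls in the refused range, a local comparison like this minimal sketch may help. It is not the chart's own check: `version_le` and `helm_affected` are hypothetical helpers, both bounds are assumed to be inclusive, and `sort -V` (GNU coreutils) is assumed to be available.

```shell
# Hypothetical helper: true when version $1 <= version $2.
version_le() {
  [ "$(printf '%s\n%s\n' "$1" "$2" | sort -V | head -n 1)" = "$1" ]
}

# Hypothetical helper: true for Helm 4.0.0 through 4.1.0 (assumed inclusive).
helm_affected() {
  v=${1#v} # drop a leading "v", as in "v4.0.0"
  version_le 4.0.0 "$v" && version_le "$v" 4.1.0
}

# Sample version strings, for illustration only.
for version in v3.0.0 v4.0.0 v4.1.1; do
  if helm_affected "$version"; then
    echo "$version: in the refused range"
  else
    echo "$version: outside the refused range"
  fi
done
```

The client version can be read with `helm version --template '{{.Version}}'`. The range matters only when the cluster serves both API versions, which this sketch does not check.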


### Chores

* bump Go SDK to v2.15.0
* **sandboxes:** add a script that installs the Agent Sandbox controller on clusters other than GKE

  `sandboxes/kubernetes/install-agent-sandbox.sh` installs upstream release v1.0.1, checks its manifest against a recorded SHA-256 checksum and pins the controller's image by digest. It changes nothing on a cluster that already has another controller unless you pass `--replace`.
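
The checksum and `--replace` guards can be sketched as two checks that run before anything is applied. This is a minimal illustration, not the script's contents: `verify_sha256` and `install_allowed` are hypothetical, the manifest is a stand-in file containing `abc`, controller detection is reduced to a yes/no argument, and `sha256sum` is assumed to be installed.

```shell
# Hypothetical helper: fail unless file $1 has SHA-256 checksum $2.
verify_sha256() {
  actual=$(sha256sum "$1" | cut -d ' ' -f 1)
  if [ "$actual" != "$2" ]; then
    echo "checksum mismatch for $1" >&2
    return 1
  fi
}

# Hypothetical helper: $1 is "yes" when another controller is present,
# $2 is the optional flag passed by the user.
install_allowed() {
  [ "$1" != yes ] || [ "${2:-}" = --replace ]
}

# Stand-in manifest; the recorded value is the SHA-256 of the bytes "abc".
manifest=$(mktemp)
printf 'abc' > "$manifest"
recorded=ba7816bf8f01cfea414140de5dae2223b00361a396177a9cb410ff61f20015ad

if verify_sha256 "$manifest" "$recorded" && install_allowed no; then
  echo "would install" # prints "would install"
fi
rm -f "$manifest"
```

The checksum fixes the manifest's contents, while pinning by digest fixes the image it runs, since a tag can later be moved to a different image.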

## [0.1.0](https://github.com/anthropics/anthropic-cli/compare/sandboxes-v0.0.1...sandboxes-v0.1.0) (2026-11-06)

### Features

* **sandboxes:** add the Helm chart, dispatcher and sandbox image for running Claude Managed Agents self-hosted sandboxes on Kubernetes
* **sandboxes:** publish the dispatcher, sandbox and sandbox source images and the Helm chart to Google Artifact Registry


### Chores

* bump Go SDK to v2.7.0
