# Self-hosted sandboxes for Claude Managed Agents

This directory holds the pieces for running Claude Managed Agents (CMA)
self-hosted sandboxes for many sessions at once, one isolated sandbox per
session: a dispatcher, the image a sandbox runs, and a recipe that deploys
both on a Kubernetes cluster. Each session gets one gVisor pod, managed by the
[Agent Sandbox](https://github.com/kubernetes-sigs/agent-sandbox) controller.
These pieces work the same against `https://api.anthropic.com` and against a
custom API base URL; the only difference is the base URL in one Secret.

Nothing here changes the `ant` CLI. The directory is its own Go module
(`sandboxes/go.mod`), so its dependencies stay out of the CLI's
module, and the dispatcher is a separate binary.

A single `cma-dispatcher` pod holds the environment key. It polls the
environment's work queue, gives each session its own sandbox pod, and
hands that pod its work secret over TLS. The work secret embeds a short-lived
session token; the sandbox pod never sees the environment key.

The sandbox pod's `fetch` container proves the pod's identity and receives the
work secret. On the upstream controller, the pod comes from a warm pool and the
container presents a Kubernetes service-account token scoped to the
dispatcher. On the GKE add-on, whose admission policy bans every
kubelet-issued credential in a sandbox pod, the dispatcher creates the sandbox
itself and puts a nonce (a random value made for that sandbox alone) in a
Secret that only the `fetch` container reads. The dispatcher accepts that
nonce as often as it is presented while the sandbox exists, but only from the
address of the sandbox's running pod. It keeps nonces in memory only, so after
a restart it accepts no earlier nonce; before handing an existing sandbox
work, it gives that sandbox a new nonce or replaces the sandbox.
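
The nonce rules can be modeled for a single sandbox in a few lines. This is a
minimal sketch, not the dispatcher's code: the function names, the nonce length
and the pod addresses are all hypothetical.

```sh
# Hypothetical model of the nonce rules for one sandbox.
pod_ip=10.0.0.7   # assumed address of the sandbox's running pod
nonce=''          # held in memory only, so it is empty at startup

# Give the sandbox a fresh random nonce (16 bytes is an assumption).
issue_nonce() {
  nonce=$(od -An -N16 -tx1 /dev/urandom | tr -d ' \n')
}

# accept <presented nonce> <source address>
# Succeeds any number of times, but only for the current nonce from the pod.
accept() {
  [ -n "$nonce" ] && [ "$1" = "$nonce" ] && [ "$2" = "$pod_ip" ]
}

# A restart loses every nonce that was issued before it.
restart() {
  nonce=''
}

issue_nonce
old=$nonce
accept "$old" "$pod_ip" && echo 'accepted from the pod'
accept "$old" 10.0.0.8 || echo 'refused from another address'
restart
accept "$old" "$pod_ip" || echo 'refused after a restart'
```

The plain string comparison keeps the sketch short; code that checks a real
secret would compare it in constant time.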

The pod's `worker` container runs `ant beta:worker run` for that one session
on a `/workspace` volume, as a different user from the `fetch` container, and
holds neither the token nor the nonce. A NetworkPolicy selects whole pods, not
containers, so a command the agent runs in the `worker` container can connect
to the dispatcher's port, just as the `fetch` container does. Connecting is not
enough, though: the dispatcher gives a work secret only to a request that
carries the token or the nonce. When the worker exits, the dispatcher deletes
the sandbox if the session is over and suspends it otherwise.
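
A minimal policy shows why the network layer cannot tell `fetch` from
`worker`: its selectors match pod labels and have no field for a container.
This is a sketch, not the chart's policy; the name, the labels and the port
are placeholders.

```sh
# Print an example NetworkPolicy; the name, labels and port are placeholders.
policy() {
  cat <<'EOF'
apiVersion: networking.k8s.io/v1
kind: NetworkPolicy
metadata:
  name: sandbox-to-dispatcher
spec:
  podSelector:              # matches the whole pod: fetch and worker alike
    matchLabels:
      app: <sandbox-pod-label>
  policyTypes: [Egress]
  egress:
    - to:
        - podSelector:      # matches pods in this policy's namespace
            matchLabels:
              app: <dispatcher-pod-label>
      ports:
        - protocol: TCP
          port: <dispatcher-port>
EOF
}

policy
```

On its own this policy would also block DNS and every other destination, so it
illustrates the selector rule rather than a deployable setup.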

The chart supports GKE, EKS and other clusters with gVisor
([Known gaps](kubernetes/README.md#known-gaps)).

## Layout

- `dispatcher/`: the Go dispatcher binary and its own README, including
  the HTTP contract the sandbox's `fetch` container speaks.
- `image/`: the sandbox image, made of `Dockerfile`, `ca-filter.sh`, `fetch.sh`
  and `worker.sh`.
- `kubernetes/`: the Helm chart that deploys the dispatcher and the sandboxes
  on a cluster, and the [install guide](kubernetes/README.md).

## Images

Each `sandboxes-vX.Y.Z` release publishes two multi-platform images
(`linux/amd64`, `linux/arm64`), tagged with the release's version:

- `us-docker.pkg.dev/anthropic-public-registry/sandboxes/cma-dispatcher`: the dispatcher
  binary on a distroless base with a CA bundle and nothing else.
- `us-docker.pkg.dev/anthropic-public-registry/sandboxes/cma-sandbox`: Alpine with `bash`,
  `curl`, `jq`, the two scripts, and the `ant` binary that `image/Dockerfile`
  pins and the release notes name.

Alongside the sandbox image, and under the same tag, each release publishes
`us-docker.pkg.dev/anthropic-public-registry/sandboxes/cma-sandbox-source`: the source of
that image's GPL and LGPL packages, in the form of Alpine's build recipes and
patches plus the upstream archives they name. It holds files only; copy them
out to read them:

```sh
docker create --name cma-sandbox-source us-docker.pkg.dev/anthropic-public-registry/sandboxes/cma-sandbox-source:<version> -
docker cp cma-sandbox-source:/src . && docker rm cma-sandbox-source
```

Each release also publishes the Helm chart, under the same version, as
`oci://us-docker.pkg.dev/anthropic-public-registry/sandboxes/charts/cma-sandboxes`.
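
One way to inspect the chart before installing it, as a minimal sketch that
assumes Helm 3.8 or later for OCI support; the `fetch_chart` helper and the
`default-values.yaml` file name are hypothetical.

```sh
chart=oci://us-docker.pkg.dev/anthropic-public-registry/sandboxes/charts/cma-sandboxes

# fetch_chart <version> (hypothetical helper): save the chart's default values,
# then download the chart archive into the current directory.
fetch_chart() {
  helm show values "$chart" --version "$1" > default-values.yaml &&
    helm pull "$chart" --version "$1"
}
```

Call it as `fetch_chart <version>` with the release's version.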

In the dispatcher image, `/usr/share/doc/cma-dispatcher` holds this
directory's license and, under `third_party/`, the license of every Go module
compiled into the binary. In the sandbox image,
`/usr/share/doc/cma-sandbox/THIRD_PARTY_NOTICES` lists every Alpine package
with its license and says where to find the source of the GPL and LGPL ones.
Beside that file, `licenses/` holds the text of each license named, and `ant/`
holds the licenses of `ant`, of Go, and of every module compiled into `ant`.
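
Both license directories are named after their image, so they can be copied
out without starting a container, which suits the distroless dispatcher image.
A minimal sketch; the `copy_licenses` helper and the container name it uses are
hypothetical.

```sh
registry=us-docker.pkg.dev/anthropic-public-registry/sandboxes

# copy_licenses <image> <version> (hypothetical helper): copy
# /usr/share/doc/<image> from the image into the current directory.
copy_licenses() {
  name="$1-licenses"   # assumed container name
  # The trailing `-` is a placeholder; the container is never started.
  docker create --name "$name" "$registry/$1:$2" - > /dev/null || return 1
  docker cp "$name:/usr/share/doc/$1" .
  rc=$?
  docker rm "$name" > /dev/null   # clean up even if the copy failed
  return "$rc"
}
```

Call it as `copy_licenses cma-dispatcher <version>` or
`copy_licenses cma-sandbox <version>`.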

The release notes list the digests, and so does the release's
`sandboxes_X.Y.Z_checksums.txt`. Put the two image digests in the chart's
`image.dispatcherDigest` and `image.sandboxDigest`, so the cluster pulls exactly
the images that the release names: a registry tag can be moved, and a digest
cannot. A cluster that admits images by policy can allow exactly those two
digests.
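
A minimal sketch of writing the two digests into a values file. The helper
names are hypothetical. An image digest has the form
`sha256:<64 hex digits>`.

```sh
# A digest is "sha256:" followed by 64 lowercase hex digits.
is_digest() {
  printf '%s\n' "$1" | grep -Eq '^sha256:[0-9a-f]{64}$'
}

# digest_values <dispatcher digest> <sandbox digest> (hypothetical helper):
# print a Helm values fragment, or fail if either argument is not a digest.
digest_values() {
  if ! is_digest "$1" || ! is_digest "$2"; then
    echo 'expected two sha256 digests' >&2
    return 1
  fi
  printf 'image:\n  dispatcherDigest: "%s"\n  sandboxDigest: "%s"\n' "$1" "$2"
}
```

Redirect the output to a file and pass that file to Helm with `-f`. The format
check catches a tag or a truncated value pasted by mistake; it does not confirm
that a digest belongs to the release.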

## License

Everything under `sandboxes/` is licensed under the Apache License 2.0; see
[LICENSE](LICENSE).
